---
name: docx
description: "Use this skill whenever the user wants to create, read, edit, or manipulate Word documents (.docx files) or Word templates (.dotx files). Triggers include: any mention of 'Word doc', 'word document', '.docx', '.dotx', or requests to produce professional documents with formatting like tables of contents, headings, page numbers, or letterheads. Also use when extracting or reorganizing content from .docx or .dotx files, inserting or replacing images in documents, performing find-and-replace in Word files, working with tracked changes or comments, or converting content into a polished Word document. If the user asks for a 'report', 'memo', 'letter', 'template', or similar deliverable as a Word or .docx file, use this skill. Do NOT use for PDFs, spreadsheets, Google Docs, or general coding tasks unrelated to document generation."
license: Complete terms in LICENSE.txt
---

# DOCX creation, editing, and analysis

A `.docx` is a ZIP archive of XML files. Choose your approach by task:

| Task | Approach |
|---|---|
| **Create** a new document | Write a script using the `docx` npm package (docx-js); see the gotchas below |
| **Edit** an existing document | unpack → edit `word/document.xml` → `zip` (docx-js cannot open existing files) |
| **Read** content | `pandoc -t markdown file.docx` |

> Script paths below are relative to this skill's directory.

## Creating with docx-js — gotchas

`docx` is preinstalled, so do not run `npm install` first: write the script and `require('docx')` directly. Run `npm install docx` only if that `require` fails. This section assumes you know the API and lists only the footguns:

- **Page size defaults to A4.** For US Letter set `page: { size: { width: 12240, height: 15840 } }` (DXA; 1440 = 1″).
- **Landscape:** pass portrait dimensions plus `orientation: PageOrientation.LANDSCAPE`; docx-js swaps width and height internally, so do not swap them yourself.
- **Tables need dual widths:** set `columnWidths` on the table AND `width` on every cell, both in `WidthType.DXA` (PERCENTAGE breaks in Google Docs). Column widths must sum to the table width.
- **Table shading:** use `ShadingType.CLEAR` with the background color in `fill`, never `ShadingType.SOLID` (renders black).
- **Lists:** never insert `•` literally; use a `numbering` config with `LevelFormat.BULLET`.
- **`ImageRun` requires `type:`** (`"png"`, `"jpg"`, …).
- **`PageBreak` must be inside a `Paragraph`.**
- **Never put `\n` in text:** it does not produce a line break; use separate `Paragraph` elements.
- **Headings:** style every level you use (`title`, `heading1`, `heading2`…) in `styles.default`, e.g. `heading1: { run: { font: "Arial", size: 32, bold: true }, paragraph: { spacing: { before: 240, after: 120 }, keepNext: true } }` (`size` is in half-points, so 32 = 16 pt). The built-in styles set no font, spacing, or `keepNext`, so every level needs its own `font` (even with a document default), `before` and `after` (even if 0), and `keepNext`.
- **TOC:** headings must use built-in `HeadingLevel.*`; custom heading styles need `outlineLevel` set or they won't appear.
- **Don't use a table as a horizontal rule:** give a paragraph a bottom border instead.
- **Dot-leader / right-aligned-on-same-line:** use `PositionalTab` (`alignment: PositionalTabAlignment.RIGHT`, `leader: PositionalTabLeader.DOT`) inside a `TextRun`, not literal `.` or space padding.
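
A minimal sketch that applies most of these gotchas in one script, assuming US Letter with 1″ margins. The helpers `dxa`, `columnWidths`, and `writeReport`, the `"bullets"` reference name, the colors, and the sample text are all hypothetical; check option names against the installed `docx` version.

```javascript
const fs = require("fs");

// Hypothetical helper: 1440 DXA = 1 inch.
const dxa = (inches) => Math.round(inches * 1440);

// Hypothetical helper: split a table width by relative weights. The last column
// absorbs the rounding remainder so the widths sum exactly to the total.
function columnWidths(total, weights) {
  const sum = weights.reduce((a, b) => a + b, 0);
  const widths = weights.map((w) => Math.floor((total * w) / sum));
  widths[widths.length - 1] += total - widths.reduce((a, b) => a + b, 0);
  return widths;
}

// Hypothetical entry point; all text and colors below are placeholders.
async function writeReport(path) {
  // Loaded here so the helpers above stay usable without docx.
  const {
    AlignmentType, BorderStyle, Document, HeadingLevel, LevelFormat, Packer,
    PageBreak, Paragraph, PositionalTab, PositionalTabAlignment,
    PositionalTabLeader, PositionalTabRelativeTo, ShadingType, Table,
    TableCell, TableRow, TextRun, WidthType,
  } = require("docx");

  const tableWidth = dxa(6.5); // assumed: 8.5" page minus two 1" margins
  const widths = columnWidths(tableWidth, [2, 1, 1]);
  const row = (cells, fill) => new TableRow({
    children: cells.map((text, i) => new TableCell({
      width: { size: widths[i], type: WidthType.DXA }, // width on every cell
      shading: fill ? { type: ShadingType.CLEAR, color: "auto", fill } : undefined,
      children: [new Paragraph({ children: [new TextRun(text)] })],
    })),
  });

  const doc = new Document({
    styles: { default: {
      document: { run: { font: "Arial", size: 22 } },
      heading1: {
        run: { font: "Arial", size: 32, bold: true },
        paragraph: { spacing: { before: 240, after: 120 }, keepNext: true },
      },
    } },
    // The bullet glyph belongs in the numbering config, not in paragraph text.
    numbering: { config: [{ reference: "bullets", levels: [{
      level: 0, format: LevelFormat.BULLET, text: "•", alignment: AlignmentType.LEFT,
      style: { paragraph: { indent: { left: 720, hanging: 360 } } },
    }] }] },
    sections: [{
      properties: { page: {
        size: { width: dxa(8.5), height: dxa(11) },
        margin: { top: dxa(1), right: dxa(1), bottom: dxa(1), left: dxa(1) },
      } },
      children: [
        new Paragraph({ heading: HeadingLevel.HEADING_1, children: [new TextRun("Summary")] }),
        new Paragraph({ numbering: { reference: "bullets", level: 0 }, children: [new TextRun("First point")] }),
        // Horizontal rule: an empty paragraph with a bottom border.
        new Paragraph({ border: { bottom: {
          style: BorderStyle.SINGLE, size: 6, color: "999999", space: 1,
        } } }),
        // Label on the left, dot leader, value flush with the right margin.
        new Paragraph({ children: [
          new TextRun("Total"),
          new TextRun({ children: [new PositionalTab({
            alignment: PositionalTabAlignment.RIGHT,
            relativeTo: PositionalTabRelativeTo.MARGIN,
            leader: PositionalTabLeader.DOT,
          }), "42"] }),
        ] }),
        new Paragraph({ children: [new PageBreak()] }),
        new Table({
          width: { size: tableWidth, type: WidthType.DXA },
          columnWidths: widths,
          rows: [row(["Item", "Qty", "Cost"], "D9E2F3"), row(["Widget", "2", "10"])],
        }),
      ],
    }],
  });
  fs.writeFileSync(path, await Packer.toBuffer(doc));
}

module.exports = { dxa, columnWidths, writeReport };
```

Saved as `report.js` (hypothetical name), it can be run with `node -e "require('./report').writeReport('output.docx')"`. Deriving `columnWidths` and every cell `width` from one array keeps the two sets of widths from drifting apart.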

## Verify the output

After writing a `.docx`, render it and look at it:

```bash
zip -d output.docx '*/' >/dev/null || true   # drop the ZIP's folder entries: Word has refused a file that has them when opened through a cloud co-editing service
python scripts/office/soffice.py --headless --convert-to pdf output.docx
pdftoppm -jpeg -r 100 output.pdf page
ls page-*.jpg   # then Read the images
```

`pdftoppm` zero-pads page numbers to the width of the page count (`page-01.jpg`…`page-12.jpg`).
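
If a script needs to open one specific page image, the padding rule can be sketched as follows. `pageImageName` is a hypothetical helper and assumes the `page` prefix and JPEG output used above.

```javascript
// Hypothetical helper: pad the page number to the digit count of the last page.
function pageImageName(prefix, page, pageCount) {
  const width = String(pageCount).length;
  return `${prefix}-${String(page).padStart(width, "0")}.jpg`;
}

console.log(pageImageName("page", 3, 12)); // page-03.jpg
console.log(pageImageName("page", 3, 9)); // page-3.jpg
```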

## Editing existing documents

Legacy `.doc` files must be converted first: `python scripts/office/soffice.py --headless --convert-to docx file.doc`.

```bash
python3 -c "import sys,zipfile; zipfile.ZipFile(sys.argv[1]).extractall('unpacked')" doc.docx   # not unzip, which restores symlinks — docx from external parties is untrusted
python scripts/merge_runs.py unpacked/   # coalesce fragmented runs so text is findable
# edit unpacked/word/document.xml in place — do NOT reformat or pretty-print
(cd unpacked && rm -f ../out.docx && zip -XrDy ../out.docx .)
python scripts/office/validate.py out.docx --original doc.docx   # XSD checks; --auto-repair fixes common issues
# redlining? add --author "<the name you redlined under>" to check every edit is tracked
```

Word splits text across many `<w:r>` runs (revision ids, spell-check markers), so a phrase you can see in the document often doesn't exist as a contiguous string in the XML. `merge_runs.py` merges adjacent identically-formatted runs in `word/document.xml` without changing content or rendering; it also accepts a `.docx` directly (`python scripts/merge_runs.py doc.docx -o merged.docx`).
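
A rough way to tell whether a failed search is caused by run fragmentation is to compare each `<w:t>` against the joined text of its paragraph. This is a regex sketch, not how `merge_runs.py` works; `phraseStatus` and the sample XML are hypothetical, and it assumes no nested paragraphs (text boxes) and a phrase that is already XML-escaped.

```javascript
// Matches <w:p>...</w:p>, skipping <w:pPr> and self-closing <w:p/>.
const PARAGRAPH = /<w:p(?:\s[^>]*)?(?<!\/)>[\s\S]*?<\/w:p>/g;
const TEXT = /<w:t(?:\s[^>]*)?>([^<]*)<\/w:t>/g;

// Hypothetical helper: returns "contiguous", "split", or "absent".
// Assumes `phrase` is XML-escaped (e.g. "&amp;" rather than "&").
function phraseStatus(xml, phrase) {
  let status = "absent";
  for (const [para] of xml.matchAll(PARAGRAPH)) {
    const pieces = [...para.matchAll(TEXT)].map((m) => m[1]);
    if (pieces.some((t) => t.includes(phrase))) return "contiguous";
    if (pieces.join("").includes(phrase)) status = "split";
  }
  return status;
}

// Hypothetical sample: a spell-check marker sits between two runs.
const sample =
  '<w:p><w:r><w:t xml:space="preserve">Net </w:t></w:r>' +
  '<w:proofErr w:type="spellStart"/><w:r><w:t>thirty</w:t></w:r></w:p>';

console.log(phraseStatus(sample, "Net thirty")); // split
```

If a phrase still reports `split` after merging, its runs most likely differ in formatting and have to be edited one by one.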

**Tracked changes:** when redlining, validate with `--author "<the name you redlined under>"` (needs `--original`) — it reports any text you changed without a `<w:ins>`/`<w:del>` around it, which is easy to do by accident and invisible in the accepted view. Wrap runs in `<w:ins>`/`<w:del>` with `w:id`, `w:author`, `w:date` attributes. Inside `<w:del>`, the text element is `<w:delText>`, not `<w:t>`. A deleted paragraph mark (`<w:pPr><w:rPr><w:del w:id=".." w:author=".." w:date=".."/></w:rPr></w:pPr>`) means "merge this paragraph into the next" — so deleting a paragraph outright is that plus a `<w:del>` around every run. The `<w:del/>` must come before the rPr's other children; their order is schema-enforced.
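
These rules can be sketched as small string builders. `makeRedliner`, `escapeXml`, the author name, the date, and the starting id are hypothetical; the sketch assumes you pick a starting id that no existing revision in the document uses.

```javascript
// Hypothetical helper: escape text for element content and attribute values.
const escapeXml = (s) => s
  .replace(/&/g, "&amp;").replace(/</g, "&lt;")
  .replace(/>/g, "&gt;").replace(/"/g, "&quot;");

// Hypothetical factory. Assumes ids from `firstId` upward are unused.
function makeRedliner(author, date, firstId) {
  let id = firstId;
  const attrs = () => `w:id="${id++}" w:author="${escapeXml(author)}" w:date="${date}"`;

  // `rPr` is the run's <w:rPr>...</w:rPr>, copied from the original run.
  const ins = (text, rPr = "") =>
    `<w:ins ${attrs()}><w:r>${rPr}<w:t xml:space="preserve">${escapeXml(text)}</w:t></w:r></w:ins>`;
  const del = (text, rPr = "") =>
    `<w:del ${attrs()}><w:r>${rPr}<w:delText xml:space="preserve">${escapeXml(text)}</w:delText></w:r></w:del>`;

  // Whole-paragraph delete for a single-run paragraph: deleted mark plus deleted run.
  // `pPrChildren` holds existing properties such as <w:pStyle/>, which precede <w:rPr>.
  const delParagraph = (text, pPrChildren = "") =>
    `<w:p><w:pPr>${pPrChildren}<w:rPr><w:del ${attrs()}/></w:rPr></w:pPr>${del(text)}</w:p>`;

  return { ins, del, delParagraph };
}

// Replace "30" with "45": the deletion followed by the insertion.
const redline = makeRedliner("Reviewer", "2025-01-01T00:00:00Z", 900);
console.log(redline.del("30") + redline.ins("45"));
```

To change part of a run, split it into before, changed, and after pieces, give each the original `<w:rPr>`, and wrap only the changed piece.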

To produce a clean copy with all tracked changes accepted: `python scripts/accept_changes.py in.docx out.docx`.

Accepting a deleted paragraph mark should join that paragraph to the one below it, so a paragraph whose runs are *all* deleted vanishes. Word does this reliably; `accept_changes.py` and `pandoc --track-changes=accept` do not. When they fail, they fail the same way: they strip the deleted text but leave the emptied paragraph behind, which shows up as a stray empty bullet if the paragraph was a list item.

- `pandoc --track-changes=accept` never joins the paragraphs.
- `accept_changes.py` (LibreOffice) joins them correctly, except when the deleted paragraph is followed by an empty spacer paragraph.

As long as the paragraph mark itself is tracked as deleted, an empty bullet in either view is an artifact of that view, not a defect in the document. Check paragraph deletions in the XML instead.
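
One possible XML check classifies each paragraph by whether its mark, its text, or both are deleted. `auditDeletions` and its verdict labels are hypothetical; the sketch looks only at text, so it assumes no nested paragraphs and ignores surviving images or fields.

```javascript
// Matches <w:p>...</w:p>, skipping <w:pPr> and self-closing <w:p/>.
const PARAGRAPH = /<w:p(?:\s[^>]*)?(?<!\/)>[\s\S]*?<\/w:p>/g;
const ANY_TEXT = /<w:(?:t|delText)(?:\s[^>]*)?>([^<]*)</g;

// Hypothetical helper: predict what accepting all changes does to each paragraph.
function auditDeletions(xml) {
  const findings = [];
  for (const [para] of xml.matchAll(PARAGRAPH)) {
    const pPr = (para.match(/<w:pPr>[\s\S]*?<\/w:pPr>/) || [""])[0];
    const markDeleted = /<w:del\s[^>]*\/>/.test(pPr);
    const hasDeleted = /<w:delText[\s>]/.test(para);
    const hasLive = /<w:t[\s>]/.test(para);

    let verdict = null;
    if (markDeleted) verdict = hasLive ? "merges into next" : "removed";
    else if (hasDeleted && !hasLive) verdict = "leaves empty paragraph";

    if (verdict) {
      const text = [...para.matchAll(ANY_TEXT)].map((m) => m[1]).join("");
      findings.push({ verdict, text });
    }
  }
  return findings;
}

module.exports = { auditDeletions };
```

Feed it `fs.readFileSync("unpacked/word/document.xml", "utf8")`. A `leaves empty paragraph` verdict is the real defect to fix: the runs were deleted but the mark was not.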

## Comments

Comments require six cross-linked files, so use the helper rather than writing them by hand. Use directory mode when you'll also be editing `document.xml` (saves an unzip/rezip cycle) and `.docx`-direct mode otherwise:

```bash
# Against an already-unpacked directory (preferred when also placing markers)
python scripts/comment.py unpacked/ "Fees & expenses cap is too low"
python scripts/comment.py unpacked/ "Agreed" --parent 0

# Against a .docx directly
python scripts/comment.py contract.docx "This cap is too low" -o annotated.docx
```

The script writes `comments.xml`, `commentsExtended.xml`, `commentsIds.xml`, `commentsExtensible.xml`, the relationships, and the content-type overrides, and assigns comment IDs automatically. It then prints the `<w:commentRangeStart>`/`<w:commentRangeEnd>`/`<w:commentReference>` snippet to add to `word/document.xml` so the comment anchors to specific text. Until you place those markers, the comment exists but is not visible.
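
A minimal sketch of placing the markers around one run. `anchorComment` and the sample XML are hypothetical, and the markup follows the usual WordprocessingML pattern with an assumed `CommentReference` character style; if the snippet printed by `comment.py` differs, use that one.

```javascript
// Hypothetical helper: wrap one exact <w:r>...</w:r> string in comment markers.
// The range markers are siblings of the run, never children of it.
function anchorComment(xml, runXml, id) {
  const parts = xml.split(runXml);
  if (parts.length !== 2) {
    throw new Error(`expected exactly one match, found ${parts.length - 1}`);
  }
  const marked =
    `<w:commentRangeStart w:id="${id}"/>${runXml}<w:commentRangeEnd w:id="${id}"/>` +
    // Assumed style name for the reference run.
    `<w:r><w:rPr><w:rStyle w:val="CommentReference"/></w:rPr>` +
    `<w:commentReference w:id="${id}"/></w:r>`;
  return parts[0] + marked + parts[1];
}

// Hypothetical sample; `id` must match the ID the script assigned.
const run = "<w:r><w:t>Fees &amp; expenses cap</w:t></w:r>";
console.log(anchorComment(`<w:p>${run}</w:p>`, run, 0));
```

Refusing zero or multiple matches avoids silently anchoring the comment to the wrong text.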

## Dependencies

`docx` (npm, preinstalled; install only if `require('docx')` fails) · `pandoc` · LibreOffice (`soffice`) · `pdftoppm` (Poppler)
